# Example Plugin

An example plugin demonstrating three Claude Code extension options: skills, legacy commands, and MCP servers.

## Structure

```
example-plugin/
├── .claude-plugin/
│   └── plugin.json            # Plugin metadata
├── .mcp.json                  # MCP server configuration
├── skills/
│   ├── example-skill/
│   │   └── SKILL.md           # Model-invoked skill (contextual guidance)
│   └── example-command/
│       └── SKILL.md           # User-invoked skill (slash command)
└── commands/
    └── example-command.md     # Legacy slash command format (see note below)
```
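The tree lists `.claude-plugin/plugin.json` as the plugin metadata file. A minimal sketch of such a file follows, assuming the common `name`, `version`, `description`, and `author` fields. All values are hypothetical placeholders, not the contents of this plugin's own manifest. JSON has no comment syntax, so the values themselves mark the placeholders.

```json
{
  "name": "hypothetical-plugin",
  "version": "0.1.0",
  "description": "Placeholder: one sentence on what the plugin provides",
  "author": {
    "name": "Placeholder Author"
  }
}
```
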

## Extension Options

### Skills (`skills/`)

Skills are the preferred format for both model-invoked capabilities and user-invoked slash commands. Create each skill as `skills/<name>/SKILL.md` and start the file with YAML frontmatter. The fields depend on how the skill is invoked:

**Model-invoked skill** (activated by task context):

```yaml
---
name: skill-name
description: Trigger conditions for this skill
version: 1.0.0
---
```
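
The frontmatter above is only the header; the skill's instructions go in the markdown body below it. A minimal sketch of a complete file, assuming a hypothetical skill named `commit-style` whose name, trigger wording, and rules are all illustrative:

```markdown
---
# Hypothetical skill: would live at skills/commit-style/SKILL.md
name: commit-style
# The description states the trigger conditions, so name concrete situations
description: Use when the user asks to write, review, or reword a Git commit message
version: 1.0.0
---

# Commit Style

When writing a commit message:

1. Summarize the change in one short imperative subject line.
2. Leave a blank line after the subject.
3. Use the body to explain why the change was made.
```

Because `description` holds the trigger conditions, wording that names specific tasks tends to activate more predictably than a generic summary such as "Helps with Git".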

**User-invoked skill** (slash command, run as `/skill-name`):

```yaml
---
name: skill-name
description: Short description for /help
argument-hint: <arg1> [optional-arg]
allowed-tools: [Read, Glob, Grep]
---
```
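
To show how these fields fit together with a prompt body, here is a minimal sketch of a hypothetical `find-todos` command. The name, arguments, and instructions are illustrative, and the sketch assumes `$ARGUMENTS` is replaced with the text typed after the command.

```markdown
---
# Hypothetical command: would live at skills/find-todos/SKILL.md
name: find-todos
description: List TODO comments under a directory
# One required argument and one optional argument
argument-hint: <directory> [keyword]
# Read-only tools are enough for a search task
allowed-tools: [Read, Glob, Grep]
---

The user provided these arguments: $ARGUMENTS

Treat the first argument as the directory to search and the second, if present,
as a keyword filter. Find the TODO comments in that directory and report each
one with its file path and line number.
```

Under that assumption, running `/find-todos src auth` would substitute `src auth` for `$ARGUMENTS`.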

### Commands (`commands/`, legacy)

> **Note:** `commands/*.md` is a legacy layout. These files load the same way as `skills/<name>/SKILL.md`; only the file layout differs. Prefer `skills/` for new plugins. This plugin keeps `commands/example-command.md` as a reference for the legacy layout.
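
For comparison with the `skills/` layout, a minimal sketch of a legacy command file, assuming a hypothetical `summarize-file` command. It also assumes that the command name comes from the filename and that `$ARGUMENTS` expands to the text typed after the command.

```markdown
---
# Hypothetical legacy command: would live at commands/summarize-file.md
# Assumption: no name field, since the filename supplies the command name
description: Summarize a file in three bullet points
argument-hint: <path>
allowed-tools: [Read]
---

Read the file at $ARGUMENTS and summarize it in three bullet points.
```

Since only the layout differs, migrating it should amount to moving the file to `skills/summarize-file/SKILL.md` and adding `name: summarize-file` to the frontmatter.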

### MCP Servers (`.mcp.json`)

Connect external tools through the Model Context Protocol (MCP). Each top-level key names a server, and its value describes how to reach that server:

```json
{
  "server-name": {
    "type": "http",
    "url": "https://mcp.example.com/api"
  }
}
```
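
The same file can declare more than one server. A minimal sketch pairing a remote HTTP server with a local process follows, assuming the `headers`, `command`, and `args` fields, the `stdio` type, and `${VAR}` expansion (including `${CLAUDE_PLUGIN_ROOT}` for the plugin's directory) are supported in your Claude Code version. The server names, the `EXAMPLE_API_TOKEN` variable, and the `server/index.js` path are hypothetical. JSON has no comments, so the server names carry that label.

```json
{
  "hypothetical-remote": {
    "type": "http",
    "url": "https://mcp.example.com/api",
    "headers": {
      "Authorization": "Bearer ${EXAMPLE_API_TOKEN}"
    }
  },
  "hypothetical-local": {
    "type": "stdio",
    "command": "node",
    "args": ["${CLAUDE_PLUGIN_ROOT}/server/index.js"]
  }
}
```

Reading the token from an environment variable keeps the secret out of the committed file.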

## Usage

- `/example-command [args]` - Run the example slash command
- The example skill (`example-skill`) activates when the task matches the trigger conditions in its `description`
- The example MCP server's tools are invoked based on task context
