---
description: An example slash command that demonstrates command frontmatter options (legacy format)
argument-hint: <required-arg> [optional-arg]
allowed-tools: [Read, Glob, Grep, Bash]
---

# Example Command (Legacy `commands/` Format)

> **Note:** This file demonstrates the legacy `commands/*.md` layout. For new plugins, prefer the `skills/<name>/SKILL.md` directory format (see `skills/example-command/SKILL.md` in this plugin). Both formats are loaded identically; only the file layout differs.

This command demonstrates slash command structure and frontmatter options.

## Arguments

The user invoked this command with: $ARGUMENTS
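
The placeholder in that line stands for the text typed after the command name. The following is a minimal sketch of that substitution, assuming plain text replacement; `expand_arguments` is a hypothetical helper, not the loader's actual code.

```python
# Built from two pieces in case the loader substitutes every occurrence in this file.
PLACEHOLDER = "$" + "ARGUMENTS"


def expand_arguments(body: str, invocation: str) -> str:
    """Hypothetical helper: insert the invocation's argument text into a command body."""
    # Everything after the first space is treated as the argument text.
    _, _, raw_args = invocation.partition(" ")
    # Assumption: unescaped text replacement of every occurrence.
    return body.replace(PLACEHOLDER, raw_args.strip())


template = "The user invoked this command with: " + PLACEHOLDER
print(expand_arguments(template, "/example-command arg1 arg2"))
# The user invoked this command with: arg1 arg2
```

In this sketch the arguments arrive as one unsplit string, so separating them is left to the command's instructions.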

## Instructions

When this command is invoked:

1. Parse the arguments the user provided
2. Perform the requested action using the allowed tools
3. Report the results to the user
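
These steps are instructions for the model rather than a script to run, but their logic can be sketched in code for illustration. The sketch assumes shell-style quoting and follows the `<required-arg> [optional-arg]` hint. The action (treating the arguments as a glob pattern and a directory) and the names `parse_args` and `run_command` are hypothetical.

```python
import shlex
from pathlib import Path
from typing import Optional, Tuple


def parse_args(raw: str) -> Tuple[str, Optional[str]]:
    """Hypothetical step 1: split the text into one required and one optional argument."""
    # Assumption: shell-style quoting, so "two words" counts as one argument.
    parts = shlex.split(raw)
    if not 1 <= len(parts) <= 2:
        raise ValueError("usage: <required-arg> [optional-arg]")
    return parts[0], (parts[1] if len(parts) == 2 else None)


def run_command(raw: str) -> str:
    """Hypothetical command: list the entries that match a glob pattern."""
    pattern, directory = parse_args(raw)
    # Step 2 (assumed action): search the given directory, or the current one.
    matches = sorted(path.name for path in Path(directory or ".").glob(pattern))
    # Step 3: report the results as a single line.
    return f"{len(matches)} match(es): {', '.join(matches)}"


print(parse_args("arg1 arg2"))  # ('arg1', 'arg2')
print(parse_args("my-argument"))  # ('my-argument', None)
```

Rejecting a missing required argument in step 1 means the action never runs on incomplete input.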

## Frontmatter Options Reference

Commands support these frontmatter fields:

- **description**: Short description shown in `/help`
- **argument-hint**: Hint shown to the user describing the expected arguments
- **allowed-tools**: Tools pre-approved for this command (reduces permission prompts)
- **model**: Model override for this command (e.g., "haiku", "sonnet", "opus")
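
To show all four fields together, here is a sample command file with a minimal sketch of reading its frontmatter. The sample values and `read_frontmatter` are hypothetical, and the sketch assumes flat `key: value` lines like those at the top of this file. It is not a YAML parser and not the loader's actual code.

```python
# Hypothetical command file that sets all four fields.
SAMPLE = """---
description: Summarize a file
argument-hint: <path> [max-lines]
allowed-tools: [Read, Grep]
model: haiku
---

Summarize the requested file.
"""


def read_frontmatter(text: str) -> dict:
    """Hypothetical helper: read flat key/value pairs between the --- delimiters."""
    lines = text.splitlines()
    if not lines or lines[0] != "---":
        return {}  # No frontmatter block.
    end = lines.index("---", 1)  # Raises ValueError if the block is never closed.
    fields = {}
    for line in lines[1:end]:
        # Assumption: one "key: value" pair per line, with no nesting.
        key, _, value = line.partition(":")
        key, value = key.strip(), value.strip()
        if key == "allowed-tools":
            # Turn "[Read, Grep]" into a list of tool names.
            fields[key] = [tool.strip() for tool in value.strip("[]").split(",")]
        else:
            fields[key] = value
    return fields


print(read_frontmatter(SAMPLE)["allowed-tools"])  # ['Read', 'Grep']
```

Real tooling should use a YAML library, which also handles quoting, comments, and multi-line values.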

## Example Usage

```
/example-command my-argument
/example-command arg1 arg2
```
