---
name: example-command
description: An example user-invoked skill that demonstrates frontmatter options and the skills/<name>/SKILL.md layout
argument-hint: <required-arg> [optional-arg]
allowed-tools: [Read, Glob, Grep, Bash]
---

# Example Command (Skill Format)

This file demonstrates the `skills/<name>/SKILL.md` layout for user-invoked slash commands. It is functionally identical to the legacy `commands/example-command.md` format: both are loaded the same way, and only the file layout differs.
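
A minimal sketch of how the two layouts can resolve to the same command, assuming the name comes from the directory in the skill layout and from the file stem in the legacy layout. The `command_name` helper is hypothetical and is not the actual loader.

```python
from pathlib import PurePosixPath


def command_name(path: str) -> str:
    """Hypothetical helper: derive a slash-command name from a file path."""
    p = PurePosixPath(path)
    # Assumption: skills/<name>/SKILL.md takes its name from the directory.
    if p.name == "SKILL.md" and p.parent.parent.name == "skills":
        return "/" + p.parent.name
    # Assumption: commands/<name>.md takes its name from the file stem.
    if p.suffix == ".md" and p.parent.name == "commands":
        return "/" + p.stem
    raise ValueError(f"unrecognized layout: {path}")


print(command_name("skills/example-command/SKILL.md"))  # /example-command
print(command_name("commands/example-command.md"))  # /example-command
```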

## Arguments

The user invoked this skill with: $ARGUMENTS

## Instructions

When this skill is invoked:

1. Parse the arguments provided by the user
2. Perform the requested action using the allowed tools
3. Report results back to the user
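
Step 1 can be sketched as follows, assuming the arguments arrive as a single string, follow shell-style quoting, and match the `<required-arg> [optional-arg]` hint in the frontmatter. The `parse_arguments` helper is hypothetical and only illustrates one reading of that hint.

```python
import shlex
from typing import Optional, Tuple


def parse_arguments(raw: str) -> Tuple[str, Optional[str]]:
    """Hypothetical helper: split raw text into (required, optional)."""
    # Assumption: shell-style quoting, so "two words" in quotes is one argument.
    tokens = shlex.split(raw)
    # The hint allows one required argument and at most one optional argument.
    if not 1 <= len(tokens) <= 2:
        raise ValueError("usage: /example-command <required-arg> [optional-arg]")
    optional = tokens[1] if len(tokens) == 2 else None
    return tokens[0], optional


print(parse_arguments("my-argument"))  # ('my-argument', None)
print(parse_arguments("arg1 arg2"))  # ('arg1', 'arg2')
```

Rejecting an empty or overlong argument list before step 2 avoids running tools on input that does not match the hint.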

## Frontmatter Options Reference

Skills in this layout support these frontmatter fields:

- **name**: Skill identifier (matches the directory name)
- **description**: Short description shown in `/help`
- **argument-hint**: Hint shown to the user describing the command's expected arguments
- **allowed-tools**: Pre-approved tools for this skill (reduces permission prompts)
- **model**: Override the model (e.g., "haiku", "sonnet", "opus")
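
A small sketch that puts all five fields in one frontmatter block and checks that `name` matches the directory. It assumes flat, single-line `key: value` pairs rather than full YAML; the `model: haiku` value is only an example, and `read_frontmatter` and `name_matches_directory` are hypothetical helpers.

```python
from pathlib import PurePosixPath
from typing import Dict

# Sample frontmatter; the model value is illustrative.
SAMPLE = """\
---
name: example-command
description: An example user-invoked skill
argument-hint: <required-arg> [optional-arg]
allowed-tools: [Read, Glob, Grep, Bash]
model: haiku
---
"""


def read_frontmatter(text: str) -> Dict[str, str]:
    """Hypothetical helper: read the fields between the two --- lines."""
    lines = text.splitlines()
    if not lines or lines[0] != "---":
        raise ValueError("missing opening ---")
    end = lines.index("---", 1)  # Raises ValueError if there is no closing ---.
    fields = {}
    for line in lines[1:end]:
        # Assumption: flat "key: value" lines; values stay as raw strings.
        key, _, value = line.partition(":")
        fields[key.strip()] = value.strip()
    return fields


def name_matches_directory(fields: Dict[str, str], skill_path: str) -> bool:
    """Hypothetical helper: compare name with the directory holding SKILL.md."""
    return fields.get("name") == PurePosixPath(skill_path).parent.name


fields = read_frontmatter(SAMPLE)
print(fields["model"])  # haiku
print(name_matches_directory(fields, "skills/example-command/SKILL.md"))  # True
```

This reader leaves `allowed-tools` as a raw string; a YAML parser would be needed to load it as a list.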

## Example Usage

```
/example-command my-argument
/example-command arg1 arg2
```
