---
name: example-skill
description: This skill should be used when the user asks to "demonstrate skills", "show skill format", "create a skill template", or discusses skill development patterns. Provides a reference template for creating Claude Code plugin skills.
version: 1.0.0
---

# Example Skill

This skill demonstrates the structure and format for Claude Code plugin skills.

## Overview

Skills are model-invoked capabilities: Claude decides on its own when to use one, based on the task context. Unlike commands (invoked by the user) or agents (spawned by Claude), skills provide contextual guidance that Claude incorporates into its responses.

## When This Skill Applies

This skill activates when the user's request involves:
- Creating or understanding plugin skills
- Finding a skill template or reference
- Discussing skill development patterns

## Skill Structure

### Required Files

```
skills/
└── skill-name/
    └── SKILL.md          # Main skill definition (required)
```
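
The layout rule above can be checked with a short script. This is a minimal sketch, assuming every immediate subdirectory of `skills/` is one skill; `find_incomplete_skills` and the two demo skill names are hypothetical.

```python
import tempfile
from pathlib import Path


def find_incomplete_skills(skills_root):
    """Hypothetical helper: list skill directories that have no SKILL.md."""
    # Assumption: each immediate subdirectory of skills_root is one skill.
    return sorted(
        entry.name
        for entry in Path(skills_root).iterdir()
        if entry.is_dir() and not (entry / "SKILL.md").is_file()
    )


# Demo with hypothetical skills in a throwaway directory.
with tempfile.TemporaryDirectory() as tmp:
    root = Path(tmp) / "skills"
    (root / "good-skill").mkdir(parents=True)
    (root / "good-skill" / "SKILL.md").touch()
    (root / "empty-skill").mkdir()
    missing = find_incomplete_skills(root)

print(missing)  # ['empty-skill']
```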

### Optional Supporting Files

```
skills/
└── skill-name/
    ├── SKILL.md          # Main skill definition
    ├── README.md         # Additional documentation
    ├── references/       # Reference materials
    │   └── patterns.md
    ├── examples/         # Example files
    │   └── sample.md
    └── scripts/          # Helper scripts
        └── helper.sh
```
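
One way to create this tree is sketched here. The file names come from the layout above; `scaffold_skill` and the skill name `my-skill` are hypothetical, and creating every optional file is an assumption made for illustration.

```python
import tempfile
from pathlib import Path

# Paths from the layout above; only SKILL.md is required.
LAYOUT = [
    "SKILL.md",
    "README.md",
    "references/patterns.md",
    "examples/sample.md",
    "scripts/helper.sh",
]


def scaffold_skill(skills_root, name):
    """Hypothetical helper: create empty files for the full skill layout."""
    skill_dir = Path(skills_root) / name
    for relative in LAYOUT:
        path = skill_dir / relative
        path.parent.mkdir(parents=True, exist_ok=True)
        path.touch(exist_ok=True)  # Leaves existing file contents intact.
    return skill_dir


# Demo with a hypothetical skill name in a throwaway directory.
with tempfile.TemporaryDirectory() as tmp:
    skill_dir = scaffold_skill(Path(tmp) / "skills", "my-skill")
    created = sorted(
        path.relative_to(skill_dir).as_posix()
        for path in skill_dir.rglob("*")
        if path.is_file()
    )

print(created)
```

Trim `LAYOUT` to the files the skill actually needs rather than shipping empty placeholders.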

## Frontmatter Options

Skills support these frontmatter fields:

- **name** (required): Skill identifier
- **description** (required): Trigger conditions that tell Claude when to use the skill
- **version** (optional): Semantic version number
- **license** (optional): License information or reference
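
The required fields above can be checked before publishing a skill. This is a minimal sketch, not how Claude Code parses frontmatter: it assumes flat, single-line `key: value` pairs instead of full YAML. `parse_frontmatter`, `missing_required`, and the sample skill are hypothetical.

```python
REQUIRED = ("name", "description")


def parse_frontmatter(text):
    """Hypothetical helper: read the fields between the two '---' lines."""
    lines = text.splitlines()
    if not lines or lines[0].strip() != "---":
        raise ValueError("missing opening '---'")
    fields = {}
    for line in lines[1:]:
        if line.strip() == "---":
            return fields
        # Assumption: flat "key: value" lines only, split on the first colon.
        key, sep, value = line.partition(":")
        if sep:
            fields[key.strip()] = value.strip()
    raise ValueError("missing closing '---'")


def missing_required(fields):
    """Hypothetical helper: list required fields that are absent or empty."""
    return [key for key in REQUIRED if not fields.get(key)]


# Hypothetical SKILL.md that omits its description.
sample = "---\nname: my-skill\nversion: 1.0.0\n---\n\n# My Skill\n"
fields = parse_frontmatter(sample)
print(missing_required(fields))  # ['description']
```

For multi-line or nested values, use a real YAML parser instead.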

## Writing Effective Descriptions

The `description` field is crucial because it tells Claude when to invoke the skill.

**Good description pattern:**
```yaml
description: This skill should be used when the user asks to "specific phrase", "another phrase", mentions "keyword", or discusses topic-area.
```

**Include:**
- Specific trigger phrases users might say
- Keywords that indicate relevance
- Topic areas the skill covers
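
The three ingredients above map directly onto the description pattern. This sketch fills the pattern in from a list of phrases, a list of keywords, and a topic; `build_description` and the sample inputs are hypothetical, and joining several keywords with "or" is an assumption.

```python
def build_description(phrases, keywords, topic):
    """Hypothetical helper: fill in the description pattern shown above."""
    quoted_phrases = ", ".join(f'"{phrase}"' for phrase in phrases)
    # Assumption: multiple keywords are joined with "or".
    quoted_keywords = " or ".join(f'"{keyword}"' for keyword in keywords)
    return (
        f"This skill should be used when the user asks to {quoted_phrases}, "
        f"mentions {quoted_keywords}, or discusses {topic}."
    )


# Hypothetical inputs for a changelog-writing skill.
description = build_description(
    phrases=["write a changelog", "draft release notes"],
    keywords=["changelog"],
    topic="release documentation",
)
print(f"description: {description}")
```

In an unquoted YAML value, a colon followed by a space is invalid and a space followed by `#` starts a comment, so quote the whole description if it contains either.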

## Skill Content Guidelines

1. **Clear purpose**: State what the skill helps with
2. **When to use**: Define activation conditions
3. **Structured guidance**: Group related information under clear headings
4. **Actionable instructions**: Provide concrete steps
5. **Examples**: Include practical examples when helpful
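
The guidelines above can be turned into a starter outline for the body of `SKILL.md`. This is a sketch under one assumption: the section headings are illustrative choices, not a required format. `render_body` and the title `My Skill` are hypothetical.

```python
# Assumption: these heading names are illustrative, not mandated.
SECTIONS = [
    ("Purpose", "State what the skill helps with."),
    ("When This Skill Applies", "Define activation conditions."),
    ("Instructions", "1. Provide concrete steps."),
    ("Examples", "Include a practical example."),
]


def render_body(title):
    """Hypothetical helper: build a markdown outline with one section per entry."""
    parts = [f"# {title}"]
    for heading, placeholder in SECTIONS:
        parts.append(f"## {heading}\n\n{placeholder}")
    return "\n\n".join(parts) + "\n"


body = render_body("My Skill")  # Hypothetical title.
print(body)
```

The headings themselves cover the structured guidance point, so it has no section of its own.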

## Best Practices

- Keep skills focused on a single domain
- Write descriptions that state exactly when the skill should activate
- Move reference material for complex skills into subdirectories such as `references/`
- Test that the skill activates for the queries you expect
- Avoid overlap with other skills' trigger conditions
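
The overlap rule above can be partly automated. This sketch assumes trigger phrases appear in double quotes, as in this skill's own description, and reports exact case-insensitive matches between pairs of skills. `trigger_phrases`, `find_overlaps`, and both sample descriptions are hypothetical.

```python
import re
from itertools import combinations


def trigger_phrases(description):
    """Hypothetical helper: extract lowercased double-quoted phrases."""
    # Assumption: every trigger phrase is wrapped in double quotes.
    return {phrase.lower() for phrase in re.findall(r'"([^"]+)"', description)}


def find_overlaps(descriptions):
    """Hypothetical helper: map each pair of skills to the phrases they share."""
    phrases = {name: trigger_phrases(text) for name, text in descriptions.items()}
    overlaps = {}
    for first, second in combinations(sorted(phrases), 2):
        shared = phrases[first] & phrases[second]
        if shared:
            overlaps[(first, second)] = sorted(shared)
    return overlaps


# Hypothetical descriptions keyed by skill name.
descriptions = {
    "skill-a": 'Use when the user asks to "create a skill template" or "show skill format".',
    "skill-b": 'Use when the user asks to "Create a skill template" or "list templates".',
}
overlaps = find_overlaps(descriptions)
print(overlaps)  # {('skill-a', 'skill-b'): ['create a skill template']}
```

Exact matching misses paraphrased overlap, so treat a clean result as a first pass and still test with real queries.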
